# Observability Agent Architecture

```mermaid
graph TD
    User[User] --> Agent[Observability Agent]
    Agent --> GitHub[GitHub MCP Server]

    Agent --> Tools[Tools]
    Tools --> WebSearch[WebSearch]
    Tools --> Read[Read Files]

    GitHub --> Docker[Docker Container]
    Docker --> API[GitHub API]

    style Agent fill:#f9f,stroke:#333,stroke-width:3px
    style GitHub fill:#bbf,stroke:#333,stroke-width:2px
```
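
The two branches of this diagram can be sketched as a plain configuration dictionary: one entry for the tools, one for the GitHub MCP server launched through Docker. This is a minimal sketch, not the agent's actual configuration. The `build_agent_config` helper, the dictionary keys, the `ghcr.io/github/github-mcp-server` image, and both environment variable names are assumptions.

```python
import os


def build_agent_config(token: str) -> dict:
    """Map the diagram onto a config dict (hypothetical helper and key names)."""
    return {
        # Tools branch: the two tools shown in the diagram.
        "tools": ["WebSearch", "Read"],
        # GitHub branch: the MCP server runs inside a Docker container.
        "mcp_servers": {
            "github": {
                "command": "docker",
                "args": [
                    "run",
                    "-i",  # keep stdin open so the agent can send messages
                    "--rm",  # remove the container when it exits
                    "-e",
                    "GITHUB_PERSONAL_ACCESS_TOKEN",  # assumed variable name
                    "ghcr.io/github/github-mcp-server",  # assumed image name
                ],
                # Environment for the docker process; `-e NAME` forwards it.
                "env": {"GITHUB_PERSONAL_ACCESS_TOKEN": token},
            }
        },
    }


# GITHUB_TOKEN is an assumed name for the host-side variable.
config = build_agent_config(os.environ.get("GITHUB_TOKEN", ""))
print(config["tools"])  # ['WebSearch', 'Read']
```

Passing `-e` with only a variable name makes Docker copy the value from the launching process's environment, so the token stays out of the argument list.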


# Communication Flow Diagram

```mermaid
sequenceDiagram
    participant User
    participant Agent
    participant MCP as GitHub MCP
    participant API as GitHub API

    User->>Agent: Query about repo
    Agent->>MCP: Connect via Docker
    Agent->>MCP: Request data
    MCP->>API: Fetch info
    API-->>MCP: Return data
    MCP-->>Agent: Process results
    Agent-->>User: Display answer
```
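
The message order in this sequence can be traced with in-memory stand-ins instead of a real container or network call. This is a minimal sketch under that assumption: `FakeGitHubAPI`, `FakeGitHubMCP`, `run_agent`, the `example/repo` name, and the returned data are all hypothetical placeholders.

```python
class FakeGitHubAPI:
    """Hypothetical stand-in that returns canned data instead of calling GitHub."""

    def fetch(self, repo: str) -> dict:
        return {"repo": repo, "default_branch": "main"}  # placeholder data


class FakeGitHubMCP:
    """Hypothetical stand-in for the MCP server; logs each message it handles."""

    def __init__(self, api: FakeGitHubAPI, trace: list) -> None:
        self.api = api
        self.trace = trace
        self.connected = False

    def connect(self) -> None:
        # A real agent would start the Docker container at this step.
        self.trace.append("Agent->MCP: connect")
        self.connected = True

    def request(self, repo: str) -> dict:
        # The diagram connects before requesting, so enforce that order.
        if not self.connected:
            raise RuntimeError("connect() must be called before request()")
        self.trace.append("Agent->MCP: request")
        self.trace.append("MCP->API: fetch")
        data = self.api.fetch(repo)
        self.trace.append("API->MCP: data")
        self.trace.append("MCP->Agent: results")
        return data


def run_agent(repo: str) -> tuple:
    """Run one query and return the answer plus the ordered message trace."""
    trace = ["User->Agent: query"]
    mcp = FakeGitHubMCP(FakeGitHubAPI(), trace)
    mcp.connect()
    data = mcp.request(repo)
    trace.append("Agent->User: answer")
    return f"{data['repo']} uses default branch {data['default_branch']}", trace


answer, trace = run_agent("example/repo")
print(answer)  # example/repo uses default branch main
print(len(trace))  # 7, one entry per arrow in the diagram
```

As in the diagram, the agent never calls the GitHub API directly; every request passes through the MCP server.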